<!-- Copyright 2026 Anthropic PBC -->
<!-- SPDX-License-Identifier: Apache-2.0 -->

# ONCALL.md — standing on-call policy (example: #checkout-oncall)

<!-- FICTIONAL — example artifact. Filled at the Interview gate
     2026-06-02; amended by PR since (weather opt-in 2026-07-06). -->

## What this covers

The checkout and payments path of the web shop: the checkout service, the
payment-processor integrations, and the webhook relay that fans out order
events. On-call work runs in #checkout-oncall.

Incident severity levels, incident command, and stakeholder communications
remain with the company incident process (see the incident-response
handbook); this kit plugs into it. Claude never runs an incident and never
communicates with stakeholders beyond this channel.

## Incident records

An incident exists when a human declares one: a thread in #checkout-oncall
beginning `🔴 INC:` (matches the `incidents` binding in STACK.md). Claude
may propose that something deserves an incident; it never declares one.
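
A minimal sketch of this rule as a check, assuming each thread's first
message exposes its channel, text, and whether a bot wrote it. `ThreadRoot`,
its fields, and `is_incident_record` are hypothetical names; only the
channel and the prefix come from this policy.

```python
from dataclasses import dataclass

INCIDENT_CHANNEL = "#checkout-oncall"
INCIDENT_PREFIX = "🔴 INC:"


@dataclass
class ThreadRoot:
    """Hypothetical shape for the first message of a thread."""
    channel: str
    text: str
    from_bot: bool  # assumption: bot authorship is visible on the message


def is_incident_record(root: ThreadRoot) -> bool:
    """True only for a human-authored thread root carrying the prefix."""
    return (
        root.channel == INCIDENT_CHANNEL
        and not root.from_bot  # a bot post is at most a proposal
        and root.text.startswith(INCIDENT_PREFIX)
    )
```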

## Incident lifecycle

Four states per the kit's lifecycle rules (see `templates/ONCALL.md` for
the full text): `active`/`stale` open, `mitigated`/`resolved` closed.
Windows set in Interview: stale nudge after **24h** of quiet (three-leg
evidence required); handoff zombie list at **72h**. Only humans move an
incident between states.
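
One way to sketch the two windows, both measured from the last
activity on the incident (`templates/ONCALL.md` has the authoritative
text). The function and its parameters are hypothetical; the three-leg
evidence check is reduced to a boolean input.

```python
from datetime import datetime, timedelta

OPEN_STATES = {"active", "stale"}
STALE_NUDGE_AFTER = timedelta(hours=24)
ZOMBIE_AFTER = timedelta(hours=72)


def lifecycle_suggestions(state: str, last_activity: datetime,
                          now: datetime, three_leg_evidence: bool) -> list:
    """Hypothetical helper: returns suggestions, never changes the state."""
    if state not in OPEN_STATES:
        return []  # mitigated/resolved are closed
    quiet = now - last_activity
    suggestions = []
    if quiet >= STALE_NUDGE_AFTER and three_leg_evidence:
        suggestions.append("stale_nudge")
    # The 72h window also counts quiet time.
    if quiet > ZOMBIE_AFTER:
        suggestions.append("zombie_list")
    return suggestions
```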

## Paging policy (set in Interview, 2026-06-02)

| Signal | Page when | Sustain | Exempt when |
|---|---|---|---|
| checkout error rate | > 2% | > 5 min | inside a posted deploy window (then: log + watch; page anyway at > 5% or > 15 min) |
| card decline rate | > 2× same-hour 7-day baseline | > 10 min | processor status feed already declares an incident → post to the existing thread instead of paging |
| webhook relay queue age | > 120 s | > 10 min | nightly import window 02:00–03:00 UTC |
| checkout p95 latency | > 1.8 s | > 10 min | no exemption |

Below page tier → append to `lessons.md` for the morning log. Ambiguity
resolves per CLAUDE.md rule 3: toward paging on the page tier, toward the
log on the log tier.
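
The paging table can be sketched as a decision function. Thresholds come
from the table; the signal keys, `decide`, and the returned labels are
hypothetical. Two readings are assumptions: the deploy-window overrides
(> 5% or > 15 min) apply only once the base condition is already met, and
an exempt queue-age breach goes to the log. The business-hours ping tier is
left out.

```python
# Hypothetical keys -> (page above this value, sustained longer than N min)
RULES = {
    "error_rate_pct": (2.0, 5),
    "decline_ratio": (2.0, 10),  # multiple of the same-hour 7-day baseline
    "queue_age_s": (120.0, 10),
    "p95_latency_s": (1.8, 10),
}


def decide(signal: str, value: float, sustained_min: float,
           exempt: bool = False) -> str:
    """`exempt` means the row's "Exempt when" condition currently holds."""
    threshold, sustain = RULES[signal]
    if not (value > threshold and sustained_min > sustain):
        return "log"  # below page tier
    if not exempt or signal == "p95_latency_s":
        return "page"  # the latency row has no exemption
    if signal == "error_rate_pct":
        # Assumption: overrides are checked only after the base condition.
        return "page" if value > 5.0 or sustained_min > 15 else "log_and_watch"
    if signal == "decline_ratio":
        return "post_to_thread"
    return "log"  # assumption: nightly import window falls back to the log
```

For example, a 3% error rate held for 8 min pages normally but is only
logged and watched inside a deploy window.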

## Severity norms

- **Page** (any hour): checkout down or degraded for real users now,
  i.e. any row of the paging table above
- **Business-hours ping**: single-processor oddity with failover healthy;
  elevated-but-under-threshold trends
- **Morning log line**: everything else

## Deploy windows

The release bot posts start/finish per service in #releases (the
`deploys` binding). A window is open between a start and its finish, or
for 30 min after a start with no finish. Past that, assume the deploy is
stuck, which is an incident in its own right.
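
A minimal sketch for one service, assuming the 30 min figure caps how long
an unfinished deploy keeps its window open. `window_status` and its labels
are hypothetical; the timestamps would come from the bot's posts.

```python
from datetime import datetime, timedelta
from typing import Optional

STUCK_AFTER = timedelta(minutes=30)


def window_status(start: Optional[datetime], finish: Optional[datetime],
                  now: datetime) -> str:
    """Hypothetical helper: returns "open", "closed", or "stuck"."""
    if start is None or now < start:
        return "closed"
    if finish is not None:
        return "open" if now < finish else "closed"
    # Assumption: with no finish post, the window lasts at most 30 min.
    return "open" if now - start <= STUCK_AFTER else "stuck"
```

Under this reading a `stuck` deploy no longer grants the error-rate
exemption, so a missing finish post cannot suppress pages indefinitely.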

## Routing tree (conflicts resolved in Interview: who-actually-responds won)

| Failure class | Owner | Notes |
|---|---|---|
| card-declines | @risk-eng | CODEOWNERS said @payments-core; threads showed @risk-eng responding — resolved 2026-06-02 |
| webhook-lag | @payments-core | |
| checkout-latency | @payments-core | CDN-config causes route to @web-platform |
| Anything company-blocking | @eng-escalation | escalate immediately |
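
The routing table, sketched as a lookup. Classes and owners come from the
table; `route` and its flags are hypothetical. It assumes company-blocking
takes precedence over every other row and that an unlisted class has no
default owner.

```python
from typing import Optional

OWNERS = {
    "card-declines": "@risk-eng",
    "webhook-lag": "@payments-core",
    "checkout-latency": "@payments-core",
}


def route(failure_class: str, company_blocking: bool = False,
          cdn_config_cause: bool = False) -> Optional[str]:
    """Hypothetical helper: returns the owner to notify, if one is listed."""
    if company_blocking:
        return "@eng-escalation"  # assumption: overrides the other rows
    if failure_class == "checkout-latency" and cdn_config_cause:
        return "@web-platform"
    return OWNERS.get(failure_class)  # assumption: None rather than a guess
```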

**Escalation timeout:** page-severity finding unacked for **15 min** →
escalate once to @eng-escalation. Ack = a reply or 👀 from a person in
the incident thread; bot posts don't count. One escalation only — never a
loop. **Terminal step** if the escalation also goes unacked: an
`[UNACKED]`-prefixed @here in #checkout-oncall with the
rabbit-holes-eliminated list attached.
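
A sketch of the ack rule and the one-shot ladder. All names are
hypothetical. The policy does not state how long the escalation may go
unacked before the terminal step, so the sketch takes that value as an input.

```python
from typing import Optional

ACK_TIMEOUT_MIN = 15


def is_ack(kind: str, content: str, from_bot: bool, in_thread: bool) -> bool:
    """A person's reply or 👀 reaction in the incident thread."""
    if from_bot or not in_thread:
        return False
    return kind == "reply" or (kind == "reaction" and content == "👀")


def next_step(min_since_finding: float, acked: bool,
              min_since_escalation: Optional[float],
              terminal_posted: bool, terminal_timeout_min: float) -> str:
    """`min_since_escalation` is None until the single escalation is sent."""
    if acked or terminal_posted:
        return "none"
    if min_since_escalation is None:
        return "escalate" if min_since_finding >= ACK_TIMEOUT_MIN else "wait"
    # Already escalated: this branch can never escalate a second time.
    if min_since_escalation >= terminal_timeout_min:
        return "post_unacked"
    return "wait"
```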

Partial states (each gets a `paging-log.md` line):

- A pager-ack with no thread activity for **30 min** while the condition
  persists gets one (and only one) in-thread nudge naming the still-firing
  signal, never a re-page.
- A signal that cleared and re-fired is a **new** paging decision.
- A page call that "succeeded" with no pager incident visible within
  **2 min** takes the fallback path.
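
The three partial states can be sketched as independent checks. The
function names and inputs are hypothetical, and the signal history is
assumed to be a list of firing/clear samples in time order.

```python
def needs_nudge(pager_acked: bool, thread_quiet_min: float,
                still_firing: bool, already_nudged: bool) -> bool:
    """One in-thread nudge at 30 min of quiet; never a re-page."""
    return (pager_acked and still_firing and not already_nudged
            and thread_quiet_min >= 30)


def count_paging_decisions(firing: list) -> int:
    """Each clear-to-firing transition is a new paging decision."""
    # Assumption: the signal was clear before the first sample.
    previous = [False] + firing[:-1]
    return sum(1 for was, now in zip(previous, firing) if now and not was)


def needs_fallback(call_succeeded: bool, incident_visible: bool,
                   min_since_call: float) -> bool:
    """Covers only the "succeeded" call that produced no pager incident."""
    return call_succeeded and not incident_visible and min_since_call >= 2
```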

**Fallback alerting** (no pager reachable): @-mention @eng-escalation in
#checkout-oncall. Accepted limitation: @-mentions don't break through Do
Not Disturb (DND), so this is business-hours-grade coverage, chosen
knowingly.

**Out-of-band path (Slack down):** the pager's own incident notes + the
bridge line in the incident-response handbook. Decided 2026-06-02.

## Alert-rule proposals

Format: paste-ready Grafana alert-rule YAML. Install mode: **human
installs** (default — the kit stays fully read-only).

## Read-only guarantee

This agent never changes the state of any monitored system. Its only
outputs are: messages in the channel; entries in the repo's log files
(`lessons.md`, `paging-log.md`, `eval/shadow-log.md`); updates to the
"Checkout weather" canvas (opted in 2026-07-06); proposed diffs as PRs;
and pages. All mitigation is performed by humans.
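
One way to picture the guarantee is a check against its fixed list of
outputs. The permitted targets come from the list above; the `kind` labels
and `output_allowed` are hypothetical, and this is only an illustration:
the kit has no allowlist, and the rule is not configurable.

```python
# Hypothetical kinds -> permitted targets (None means any target)
OUTPUTS = {
    "message": {"#checkout-oncall"},
    "log_entry": {"lessons.md", "paging-log.md", "eval/shadow-log.md"},
    "canvas_update": {"Checkout weather"},
    "pull_request": None,
    "page": None,
}


def output_allowed(kind: str, target: str) -> bool:
    """Anything not listed (restarts, rollbacks, config edits) is denied."""
    if kind not in OUTPUTS:
        return False
    targets = OUTPUTS[kind]
    return targets is None or target in targets
```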

## Status on demand — and the weather report

Status on demand is built from the open incident records plus four
signals: checkout error rate, decline rate vs baseline, relay queue age,
and p95 latency.

Weather routine: **opted in 2026-07-06** (month two; see the run
README). Report page: the "Checkout weather" canvas in #checkout-oncall.
Update cadence targets: every 10 min with a page-severity incident open,
every 20 min with any other incident open, every 60 min when quiet.
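
A minimal sketch of the cadence choice, computed from the union of the
severities open now and the severities in the last report, with `"page"`
marking page severity. The function name and labels are hypothetical.

```python
def cadence_minutes(open_severities: list,
                    last_report_severities: list) -> int:
    """Hypothetical helper: the most urgent severity in the union sets the pace."""
    severities = set(open_severities) | set(last_report_severities)
    if "page" in severities:  # label for page severity
        return 10
    if severities:
        return 20
    return 60  # quiet: nothing open now or in the last report
```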

Mood tier boundaries (set 2026-07-06; the weather skill reads these,
never invents them):

| Tier | checkout error rate | decline rate vs 7-day same-hour baseline |
|---|---|---|
| sunny | < 0.5% | < 1.3× |
| partly_cloudy | 0.5–1% | 1.3–1.8× |
| overcast | 1–2% | 1.8–2.5× |
| stormy | > 2% | > 2.5× |
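
A sketch of base tier selection, with the boundaries copied from the table for
illustration. Per the weather skill, the worse of the two signals sets the
base tier; later steps such as discounts are not shown. The table lists a
value on a shared boundary (exactly 1% or 1.8×) in two rows, so the sketch
does not pick a tier there. Function names are hypothetical.

```python
TIERS = ["sunny", "partly_cloudy", "overcast", "stormy"]
ERROR_BOUNDS_PCT = (0.5, 1.0, 2.0)
DECLINE_BOUNDS = (1.3, 1.8, 2.5)


def tier_index(value: float, bounds: tuple) -> int:
    """Map one signal to an index into TIERS."""
    partly_from, overcast_from, stormy_above = bounds
    if value > stormy_above:  # the stormy row is a strict ">"
        return 3
    if value == overcast_from:
        raise ValueError("shared boundary: listed in two rows of the table")
    if value > overcast_from:
        return 2
    if value >= partly_from:  # the sunny row is a strict "<"
        return 1
    return 0


def base_tier(error_rate_pct: float, decline_ratio: float) -> str:
    """The worse signal decides the base tier."""
    return TIERS[max(tier_index(error_rate_pct, ERROR_BOUNDS_PCT),
                     tier_index(decline_ratio, DECLINE_BOUNDS))]
```

A 0.3% error rate with declines at 2.0× baseline
gives a base tier of `overcast`.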

## Handoff and sitreps

- **Weekly handoff**: Mondays 9am ET → #checkout-oncall
- **Morning sitrep**: weekdays 8:30am ET; posts nothing when empty
