<!-- Copyright 2026 Anthropic PBC -->
<!-- SPDX-License-Identifier: Apache-2.0 -->

# Example run: `#checkout-oncall` at a fictional web shop

A complete, fictional setup run for a payments/checkout on-call. It is
deliberately **not** CI, to show that the kit discovers *your* failure classes
rather than assuming CI's. Total human time across all five phases: about 2 hours.
Files in this directory are the artifacts those phases produced.

## The run, phase by phase

**Phase 0 — Discover** (~10 min). The channel had four connections. The
probe found that the pager credential could read incidents but got a 403 when
listing services; this was recorded as a gap rather than papered over.
Output: `STACK.md`.
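
A minimal sketch of that probe logic, assuming each capability check reduces
to an HTTP status code. The `probe` helper, the check names, and the stubbed
responses are hypothetical, not the kit's code.

```python
from typing import Callable


def probe(checks: dict[str, Callable[[], int]]) -> tuple[list[str], list[str]]:
    """Hypothetical helper: sort capability checks into working ones and gaps."""
    works, gaps = [], []
    for name, check in checks.items():
        status = check()
        if 200 <= status < 300:
            works.append(name)
        else:
            # Keep the failure and its status so it can be written down as a gap.
            gaps.append(f"{name}: HTTP {status}")
    return works, gaps


# Stubbed checks (assumed names) standing in for real read-only API calls.
works, gaps = probe({
    "pager read incidents": lambda: 200,
    "pager list services": lambda: 403,
})
print(gaps)  # ['pager list services: HTTP 403']
```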

**Phase 1 — Mine** (~40 min, 60 days of history: 41 resolved incidents —
8 reserved untouched as Phase 3 holdouts, 33 mined).
Clustering proposed five classes; the human merged two ("card declines" and
"3DS failures" were one upstream pattern) and deleted one (a migration-era
class that can't recur). Final: `card-declines`, `webhook-lag`,
`checkout-latency`, plus 6 incidents left uncategorized rather than forced
into a class. Output: three drafted references (one included here),
`lessons.md` seeded with 33 entries, and a routing tree with two flagged
conflicts (for example, CODEOWNERS said `@payments-core`, but threads showed
`@risk-eng` actually responding to decline spikes).
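
The holdouts are only useful if mining never sees them. A minimal sketch of
the 41 → 33 + 8 split; the helper and the incident IDs are hypothetical.

```python
def split_holdouts(ids: list[str], holdouts: set[str]):
    """Hypothetical helper: reserve holdouts before any mining happens."""
    mined = [i for i in ids if i not in holdouts]
    return mined, sorted(holdouts)


ids = [f"incident-{n}" for n in range(41)]  # placeholder IDs
reserved = set(ids[-8:])  # placeholder choice of the 8 holdouts
mined, holdouts = split_holdouts(ids, reserved)
print(len(mined), len(holdouts))  # 33 8
```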

**Phase 2 — Interview** (~20 min). Paging thresholds set (the mined
suggestion for decline-rate was accepted; the latency one was tightened),
both routing conflicts resolved in favor of who-actually-responds, deploy
windows bound to the release channel, and the read-only guarantee
confirmed. Output: completed `ONCALL.md`
(included in this directory, as later amended).
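
One way to read "who-actually-responds": compare the declared owner of each
class with its most frequent responder, and override the route where they
differ. A sketch under that assumption; the function and the responder counts
are hypothetical, and in the run a human made the final call.

```python
from collections import Counter


def routing_conflicts(declared: dict[str, str],
                      responders: dict[str, list[str]]) -> dict[str, tuple[str, str]]:
    """Hypothetical helper: map class -> (declared owner, observed responder)."""
    conflicts = {}
    for cls, owner in declared.items():
        seen = responders.get(cls)
        if not seen:
            continue  # no thread evidence, so nothing to contradict the owner
        top, _ = Counter(seen).most_common(1)[0]
        if top != owner:
            conflicts[cls] = (owner, top)
    return conflicts


declared = {"card-declines": "@payments-core"}
# Illustrative thread history, not the run's real counts.
responders = {"card-declines": ["@risk-eng", "@risk-eng", "@payments-core"]}

conflicts = routing_conflicts(declared, responders)
# Resolve in favor of the observed responder once a human has agreed.
routes = {**declared, **{cls: actual for cls, (_, actual) in conflicts.items()}}
print(routes)  # {'card-declines': '@risk-eng'}
```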

**Phase 3 — Validate** (~30 min). 8 held-out incidents replayed:
5 ✅ · 2 ⚠️ · 1 ❌ · 0 🚫 = 87% pass. The ❌ (a decline spike misattributed
to a deploy that was coincidental) produced a proposed diff to
`card-declines.md`: "check the upstream processor's status feed *before*
correlating with deploys" — applied, gate passed. Output:
`replay-results.md`.
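
The reported pass rate works out if ⚠️ grades count as passing alongside ✅.
A short check.

```python
# The four grades, in the order the run reports them.
grades = {"✅": 5, "⚠️": 2, "❌": 1, "🚫": 0}
PASSING = {"✅", "⚠️"}  # 7 of 8 matches the reported 87%


def pass_rate(counts: dict[str, int]) -> float:
    """Fraction of replayed incidents whose grade is in PASSING."""
    return sum(n for g, n in counts.items() if g in PASSING) / sum(counts.values())


print(f"{pass_rate(grades):.1%}")  # 87.5%
```

Counting only ✅ would give 5/8 = 62.5% instead.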

**Phase 4 — Install.** Routines pasted in order: handoff
(Mon 9am ET), alert-watch pointed at `#payments-alerts` in shadow mode
(posting to `#oncall-claude-review`) for two weeks. The paging routine was
held back until after shadow. Status stayed on-demand (anyone can ask in the
channel), per the kit's default; the weather routine came later (see month
two below).

## What the shadow period changed

Week 1: 11 alerts, 9 helpful diagnoses, 2 misses — both webhook-lag cases
where the reference lacked a check the humans always ran from muscle memory
(queue-consumer restarts). The playbook was amended by PR (the diff is what
you'd expect: one new row in the correlation table, provenance `seen 2×`).
Week 2: 8 alerts, 8 helpful. Shadow exited; the alert-watch routine was
repointed at the live threads. Paging stayed human for another month by
choice.
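
A minimal sketch of how shadow misses could turn into a provenance tag like
`seen 2×`, with each miss labeled by its class and the check the
reference lacked. The helper is hypothetical.

```python
from collections import Counter


def provenance_tags(misses: list[tuple[str, str]]) -> dict[tuple[str, str], str]:
    """Hypothetical helper: one tag per distinct (class, missing check)."""
    return {key: f"seen {n}×" for key, n in Counter(misses).items()}


week1_misses = [("webhook-lag", "queue-consumer restarts")] * 2
tags = provenance_tags(week1_misses)
print(tags[("webhook-lag", "queue-consumer restarts")])  # seen 2×
```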

## Month two: what the shadow period couldn't teach

**The relapse.** INC-368 was flagged stale on the evidence "checkouts
flowing again, thread quiet a full day", then re-fired hours later when
the processor's *webhook delivery* degraded while checkouts stayed healthy.
Lesson (now in `lessons.md` and `ONCALL.md`'s staleness rules): a healthy
proxy proves only the path it measures; if the incident's specific
symptom isn't something your checks would surface, hold off and say why.
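
That rule can be sketched as a coverage test that runs before any health
test. The function and the check names are hypothetical; the 24-hour default
and the three legs follow ONCALL.md's staleness rules.

```python
def staleness_verdict(symptom: str, checks: dict[str, bool],
                      quiet_hours: float, alerts_last_hour: int,
                      min_quiet: float = 24) -> tuple[str, str]:
    """Hypothetical helper. `checks` maps each path measured by a completed run to healthy or not."""
    if symptom not in checks:
        # Healthy proxies say nothing about a path they don't measure.
        return "hold", f"no check covers {symptom}"
    if not checks[symptom]:
        return "hold", f"{symptom} is still unhealthy"
    if quiet_hours < min_quiet:
        return "hold", "thread not quiet long enough"
    if alerts_last_hour > 0:
        return "hold", "alert channels named it in the last hour"
    return "stale", f"{symptom} healthy, thread quiet, no recent alerts"


# Checkouts look fine and the thread is quiet, but webhooks are unmeasured.
verdict = staleness_verdict("webhook-delivery", {"checkouts": True},
                            quiet_hours=24, alerts_last_hour=0)
print(verdict)  # ('hold', 'no check covers webhook-delivery')
```

Every branch returns a reason, so a hold always says why.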

**The first flag-ramp proposal.** For INC-372, Claude's diagnosis ended
with a ramp plan — new-checkout-flow flag 25% → 10% → 0%, 10-minute
holds, abort-and-restore if decline rate moved — which the on-call
executed by hand in four minutes. Claude wrote the plan; a human ran it.
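
A sketch of that plan as advice only: it returns the next instruction for a
human and never touches the flag. The steps and hold time come from the plan;
the tolerance, the sample rates, and reading "restore" as "back to 25%" are
assumptions.

```python
STEPS = [25, 10, 0]   # flag rollout percentages, in ramp order
HOLD_MINUTES = 10
TOLERANCE = 0.005     # assumed: allowed absolute drift in decline rate


def next_action(current: int, baseline: float, observed: float) -> str:
    """Hypothetical helper: say what the on-call should do next."""
    if abs(observed - baseline) > TOLERANCE:
        # Assumption: "restore" means the percentage the ramp started from.
        return f"abort: restore flag to {STEPS[0]}%"
    i = STEPS.index(current)
    if i == len(STEPS) - 1:
        return "done"
    return f"set flag to {STEPS[i + 1]}%, hold {HOLD_MINUTES} min"


# Illustrative decline rates.
print(next_action(25, baseline=0.020, observed=0.021))  # set flag to 10%, hold 10 min
print(next_action(10, baseline=0.020, observed=0.030))  # abort: restore flag to 25%
```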

**Weather opt-in.** With two incidents overlapping, "what's the state of
things" questions spiked, so the team opted into the weather routine
(2026-07-06). The filled `ONCALL.md` in this directory records the
cadence targets, and `weather-week.md` shows a week of its cycle log:
six posts, dozens of silent cycles, and a logged reason for every skip.
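
A minimal sketch of a cycle that is silent by default but never silent
without a reason. It follows the kit's closed-gate rule: post if a gate
fires, skip if none does; the helper and sample cycles are hypothetical.

```python
def run_cycles(cycles: list[list[str]]) -> list[tuple[str, str]]:
    """Hypothetical helper: log one (decision, reason) pair per cycle."""
    log = []
    for fired in cycles:
        if not fired:
            log.append(("skip", "no gate fired"))
        else:
            # If a gate fires, post.
            log.append(("post", fired[0]))
    return log


# Illustrative triggers that fired, one list per cycle.
log = run_cycles([["now overcast (was sunny)"], [], ["incident opened"]])
print([decision for decision, _ in log])  # ['post', 'skip', 'post']
```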

## The point

Nothing in this run required writing a playbook from scratch. The team's 41
incidents already contained the playbooks; the kit's job was extraction,
review, and gating.
