<!-- Copyright 2026 Anthropic PBC -->
<!-- SPDX-License-Identifier: Apache-2.0 -->

# STACK.md — capability → connection map (fictional example)

<!-- FICTIONAL — example artifact. Written at the Phase 0 gate. -->

Generated: 2026-06-02 · Channel: #checkout-oncall · Probed by: oncall-setup

| Capability | Bound to | Probe result | Notes |
|---|---|---|---|
| `metrics` | the Grafana connection | ✅ listed dashboards; read checkout.* series | key dashboards: "Checkout funnel", "Payments SLO" |
| `logs` | the CloudWatch Logs connection | ✅ ran a test query | groups: /svc/checkout, /svc/webhook-relay |
| `pager` | the Opsgenie connection | ⚠️ read last 5 incidents OK; listing services returned 403 | read-only key lacks service scope; see Gaps |
| `code` | the GitHub connection | ✅ read CODEOWNERS, recent PRs | repos: shop/checkout, shop/webhook-relay |
| `alert-channels` | #payments-alerts, #checkout-oncall | ✅ member of both | #payments-alerts is automated-only |
| `deploys` | #releases channel | ✅ readable | release bot posts start/finish per service |
| `incidents` | threads in #checkout-oncall | ✅ can read and post to incident records | humans declare an incident by starting a "🔴 INC:" thread |
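
A minimal sketch of how individual checks could roll up into the "Probe result"
marker: `pager` shows ⚠️ because one check passed and another returned 403. It
assumes each check reports an HTTP-style status code. The function name, the
check labels, the 200 codes, and the ❌ marker for a fully failed probe are
hypothetical, not taken from oncall-setup.

```python
from typing import Dict

OK = "✅"
PARTIAL = "⚠️"
FAILED = "❌"  # assumption: no fully failed probe appears in the table


def probe_marker(checks: Dict[str, int]) -> str:
    """Hypothetical roll-up of {check label: status code} into one marker."""
    # Assumption: any 2xx status counts as a passing check.
    passed = [200 <= status < 300 for status in checks.values()]
    if passed and all(passed):
        return OK
    if any(passed):
        return PARTIAL
    # Every check failed, or no check ran at all.
    return FAILED


# Hypothetical check labels mirroring the `pager` and `logs` rows.
pager_marker = probe_marker({"read incidents": 200, "list services": 403})
logs_marker = probe_marker({"test query": 200})
```

Treating "no checks ran" as a failure keeps an unprobed binding from being
recorded as healthy.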

## Gaps

- `pager` service listing returns 403 → the routing tree uses Slack group
  handles instead of pager escalation policies. Fix: add service scope to the
  key, then regenerate this file.
- No synthetic-checkout probe is connected → the sitrep reports real-traffic
  signals only. Low traffic produces few signals, so degradation during quiet
  hours may be detected late. Accepted for now (Interview, 2026-06-02).
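
The `pager` fallback can be sketched as follows. The routing tree in
`ONCALL.md` maps each failure class to an owner. The function name and the
policy name are hypothetical placeholders; the failure classes and Slack group
handles come from `ONCALL.md`, and the 403 comes from this file.

```python
from typing import Dict


def routing_targets(
    list_services_status: int,
    escalation_policies: Dict[str, str],
    slack_handles: Dict[str, str],
) -> Dict[str, str]:
    """Hypothetical: pick one routing target per failure class."""
    if list_services_status == 403:
        # Key lacks service scope: route every failure class by Slack group handle.
        return dict(slack_handles)
    if not 200 <= list_services_status < 300:
        # This sketch treats other errors as unexpected and stops.
        raise RuntimeError(f"listing services failed: {list_services_status}")
    # Prefer a policy where one exists; keep the handle for the rest.
    return {**slack_handles, **escalation_policies}


# Handles from ONCALL.md; hypothetical policy name, for illustration only.
handles = {
    "card-declines": "@risk-eng",
    "webhook-lag": "@payments-core",
    "checkout-latency": "@payments-core",
}
policies = {"checkout-latency": "example-checkout-policy"}

before_fix = routing_targets(403, {}, handles)
after_fix = routing_targets(200, policies, handles)
```

Falling back only on 403 keeps the known scope gap separate from a pager
outage, which this sketch surfaces as an error.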

## Access posture

All bindings are read-only. Exceptions: none.
