<!-- Copyright 2026 Anthropic PBC -->
<!-- SPDX-License-Identifier: Apache-2.0 -->

# Triage reference: card declines (fictional example)

<!-- FICTIONAL — example artifact. Drafted by oncall-setup Phase 1 from 14
     incidents, 2026-04 → 2026-06. Amended once after replay (see repo
     README): processor-status check moved ahead of deploy correlation. -->

## Symptoms

- Decline rate above baseline on the "Payments SLO" dashboard
- Support reports of "card doesn't work" clustering in time
- Checkout conversion dip with flat traffic
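
Two of these symptoms are plain arithmetic. A minimal sketch, assuming raw
counts are available for a baseline window and a current window; the function
names, thresholds, and counts are hypothetical, not values from the dashboard.

```python
# Hypothetical helpers; all thresholds below are assumptions, tune locally.

def decline_rate_above_baseline(declines, attempts, baseline, factor=1.5):
    """True if the current decline rate exceeds baseline by `factor`."""
    return declines / attempts > factor * baseline


def conversion_dip_flat_traffic(base_visits, base_orders, visits, orders,
                                traffic_tol=0.05, min_dip=0.10):
    """True if conversion fell while traffic stayed roughly unchanged."""
    traffic_change = abs(visits - base_visits) / base_visits
    # Relative drop in orders per visit versus the baseline window.
    dip = 1 - (orders / visits) / (base_orders / base_visits)
    return traffic_change <= traffic_tol and dip >= min_dip


# Made-up counts: 9% declines against a 5% baseline.
print(decline_rate_above_baseline(90, 1000, baseline=0.05))   # True
# Made-up counts: traffic up 1%, conversion down about 21%.
print(conversion_dip_flat_traffic(10000, 300, 10100, 240))    # True
```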

## First checks (in order)

1. **Scope.** `metrics`: break the decline rate down by processor, card
   network, and region. Is the spike in one slice or in all of them?
   *(one processor ≈ upstream; all slices ≈ us)*
2. **Upstream status first.** Check the processor's status feed BEFORE
   correlating with our deploys: two past incidents merely coincided with
   deploys and were misattributed to them. *(added after replay ❌,
   2026-06-02)*
3. **Timeline.** Compare the onset against the `deploys` (#releases) window
   and any risk-rule changes *(seen: risk-rule pushes don't post to
   #releases, so check the rules changelog explicitly)*.
4. **Read declines honestly.** `logs`: sample 20 decline reasons and sort
   them by origin. Issuer declines, gateway errors, and our own risk
   rejections are three different incidents.
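
Steps 1, 3, and 4 can be sketched as small functions over exported data. This
is a minimal sketch, assuming attempts arrive as dicts; the field names,
reason codes, 2× spike factor, and 30-minute lookback are hypothetical. Step 2
is left out because it is a read of the processor's status feed, done before
step 3.

```python
import random
from collections import Counter
from datetime import datetime, timedelta


def scope(attempts, key, baseline, factor=2.0):
    """Step 1: which slices of `key` spiked? (factor is an assumption)"""
    totals, declines = Counter(), Counter()
    for attempt in attempts:
        totals[attempt[key]] += 1
        declines[attempt[key]] += int(attempt["declined"])
    spiked = sorted(s for s in totals
                    if declines[s] / totals[s] > factor * baseline)
    if not spiked:
        return "none", spiked
    if len(spiked) == len(totals):
        return "all", spiked
    return ("one" if len(spiked) == 1 else "some"), spiked


def changes_before(onset, deploys, rule_changes,
                   lookback=timedelta(minutes=30)):
    """Step 3: merge both change sources, since rule pushes skip #releases."""
    events = [(t, "deploy") for t in deploys]
    events += [(t, "risk-rule") for t in rule_changes]
    return sorted(e for e in events if onset - lookback <= e[0] <= onset)


# Hypothetical reason codes; real ones depend on the processor and gateway.
ORIGIN = {
    "do_not_honor": "issuer",
    "insufficient_funds": "issuer",
    "gateway_timeout": "gateway",
    "risk_rule_block": "risk",
}


def origins(reasons, n=20):
    """Step 4: sample up to n reasons and count them by origin."""
    sample = random.sample(reasons, min(n, len(reasons)))
    counts = Counter(ORIGIN.get(r, "unknown") for r in sample)
    return dict(sorted(counts.items()))


# Made-up data: processor A declines 4 of 10, processor B declines 1 of 20.
attempts = [{"processor": "A", "declined": i < 4} for i in range(10)]
attempts += [{"processor": "B", "declined": i < 1} for i in range(20)]
print(scope(attempts, "processor", baseline=0.05))  # ('one', ['A'])

onset = datetime(2026, 6, 2, 12, 0)
found = changes_before(onset,
                       deploys=[datetime(2026, 6, 2, 9, 0)],
                       rule_changes=[datetime(2026, 6, 2, 11, 50)])
print([kind for _, kind in found])  # ['risk-rule']

print(origins(["do_not_honor", "risk_rule_block", "risk_rule_block"]))
# {'issuer': 1, 'risk': 2}
```

Run `scope` once per dimension (processor, card network, region). Unmapped
reasons land in `unknown` rather than being forced into one of the three
origins.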

## Correlation table

| If you see | And | It usually means | Then |
|---|---|---|---|
| One processor's declines spiked | its status feed shows degradation | upstream outage | propose failover per runbook; route @payments-core *(seen 5×: INC-311, 318, 322, 340, 347)* |
| Declines up only for one card network | issuer-decline codes dominate | issuer-side event, not ours | comms to support, no code action *(seen 3×: INC-315, 329, 351)* |
| Our risk rejections spiked | a risk-rule change in the window | rule over-matching | propose rule rollback; route @risk-eng *(seen 4×: INC-320, 331, 338, 344)* |
| Gateway 5xx mixed with declines | checkout deploy in window | our regression presenting as declines | treat as deploy-rollout class instead *(seen 2×: INC-325, 342)* |
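
Each row is an AND of two observations, which can be sketched as a lookup. A
minimal sketch, assuming the first checks have been reduced to a set of
signal names; those names and `match_rows` are hypothetical, while the
meanings and actions are paraphrased from the table.

```python
# Signal names are hypothetical labels for the "If you see" / "And" columns.
ROWS = [
    ({"one_processor_spiked", "status_feed_degraded"},
     "upstream outage", "propose failover; route @payments-core"),
    ({"one_network_spiked", "issuer_codes_dominate"},
     "issuer-side event", "comms to support, no code action"),
    ({"risk_rejections_spiked", "risk_rule_changed"},
     "rule over-matching", "propose rule rollback; route @risk-eng"),
    ({"gateway_5xx_mixed", "checkout_deploy_in_window"},
     "our regression", "treat as deploy-rollout class"),
]


def match_rows(signals):
    """Return (meaning, action) for every row with BOTH signals present."""
    return [(meaning, action) for needed, meaning, action in ROWS
            if needed <= signals]


# A deploy in the window does not match a row on its own.
seen = {"one_processor_spiked", "status_feed_degraded",
        "checkout_deploy_in_window"}
print(match_rows(seen))
# [('upstream outage', 'propose failover; route @payments-core')]
```

The table sets no priority between rows, so the sketch returns every match.
Zero or several matches is a cue to revisit the first checks rather than pick
one.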

## Known causes

`lessons.md` tag: `#card-declines` (14 entries).

## Escalation

- Sustained decline-rate breach (as defined in ONCALL.md) → page severity
- Routing: upstream/gateway → @payments-core · risk rules → @risk-eng
  *(threads showed @risk-eng responding but CODEOWNERS disagreed; resolved in
  Interview, 2026-06-02)*
- Expected window: failover ~15 min; rule rollback ~10 min. Blown window →
  treat the classification as wrong; re-run the first checks with the
  ruled-out branches back in play.
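
The blown-window rule can be sketched as a timer check. A minimal sketch,
assuming the approximate windows are treated as hard cutoffs; `next_step`,
the action keys, and the branch names are hypothetical.

```python
from datetime import datetime, timedelta

# Assumption: "~15 min" and "~10 min" are used as exact cutoffs.
EXPECTED = {
    "failover": timedelta(minutes=15),
    "rule_rollback": timedelta(minutes=10),
}


def next_step(action, started, now, recovered, active, ruled_out):
    """Return (step, branches to consider) for a mitigation in progress."""
    if recovered:
        return "done", set()
    if now - started <= EXPECTED[action]:
        return "wait", set(active)
    # Window blown: distrust the classification and reopen every branch.
    return "rerun_first_checks", set(active) | set(ruled_out)


started = datetime(2026, 6, 2, 12, 0)
step, branches = next_step("rule_rollback", started,
                           now=started + timedelta(minutes=12),
                           recovered=False,
                           active={"risk_rule"},
                           ruled_out={"upstream", "deploy"})
print(step, sorted(branches))
# rerun_first_checks ['deploy', 'risk_rule', 'upstream']
```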
