<!-- Copyright 2026 Anthropic PBC -->
<!-- SPDX-License-Identifier: Apache-2.0 -->

# One week of the checkout weather routine (fictional, excerpted from the cycle log)

<!-- FICTIONAL — example artifact. Routine fires every 10 min; cadence
     guard targets 60 min quiet / 20 min with an incident open. -->
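
The routine fires every 10 minutes, but most firings stop at the cadence
guard. A minimal sketch of that check, using the 60 min quiet and 20 min
incident targets. The function name is hypothetical; the comparison
follows the weather skill, which exits early when less than the target
minus 2 minutes has passed since the last report.

```python
from datetime import timedelta

QUIET_GAP = timedelta(minutes=60)     # target gap with no incident open
INCIDENT_GAP = timedelta(minutes=20)  # target gap while an incident is open
JITTER = timedelta(minutes=2)         # absorbs scheduler jitter


def should_run_full_cycle(since_last_full: timedelta, incident_open: bool) -> bool:
    """Hypothetical helper: True means full cycle, False means early-exit."""
    target = INCIDENT_GAP if incident_open else QUIET_GAP
    # Early-exit when the gap is under target minus 2 minutes.
    return since_last_full >= target - JITTER


# Tue 13:40: quiet, last full cycle 30m ago
print(should_run_full_cycle(timedelta(minutes=30), incident_open=False))  # False
# Tue 15:30: incident open, last full cycle 20m ago
print(should_run_full_cycle(timedelta(minutes=20), incident_open=True))   # True
```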

```
Tue 13:10  full cycle · sunny · no gate fired · skip ("channel picture current")
Tue 13:40  cadence guard: quiet, target 60m, last full cycle 30m ago · early-exit
Tue 14:10  full cycle · decline rate 1.9× baseline and climbing (overcast
           per the ONCALL.md tier table) · POSTED · trigger:
           "now overcast (was sunny)" — worsening posts immediately (gate 6)
Tue 15:10  full cycle · INC-371 declared minutes earlier (card declines,
           IC: Dana Osei) · POSTED · trigger: "incident opened" · target
           gap now 20m while it stays open
Tue 15:30  full cycle · mood computed partly_cloudy · HELD (improvement
           needs a confirming cycle) · skip
Tue 15:50  full cycle · hold confirmed · POSTED · trigger:
           "now partly_cloudy (was overcast)"
Wed 03:20  full cycle · metrics fetch FAILED · data_gaps=["metrics"] ·
           mood held at partly_cloudy (a missing signal is not a green
           signal — rule 18) · skip
Wed 09:40  full cycle · backlog_discount_applied=true — decline-rate p90
           still elevated from Tuesday's spike draining through the
           trailing window, current-health signals all green · capped at
           partly_cloudy · gate 6 fired on the flag flip · POSTED ·
           trigger: "elevated numbers are backlog, not live"
Thu 16:40  POSTED · trigger: "INC-371 resolved (still partly_cloudy:
           checkout p95 backlog draining)"
Fri 09:00  POSTED · trigger: "4h check-in" — last post would mislead a
           fresh reader (dominant cause changed)
```
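
The three mood judgments in the log (the Tue 15:30 hold, the Wed 03:20
data-gap floor, the Wed 09:40 backlog cap) can be sketched as one
function. This is a reading of the log, not the routine's real code. It
uses the four tiers, ordered sunny, partly_cloudy, overcast, stormy,
and "capped" means "no worse than
partly_cloudy". `MoodState`, `settle`, and every flag name except
`backlog_discount_applied` are hypothetical, as are the computed moods
fed in for the two Wednesday cycles.

```python
from dataclasses import dataclass
from typing import FrozenSet, Optional, Sequence

# Four tiers, higher number = worse weather.
SEVERITY = {"sunny": 0, "partly_cloudy": 1, "overcast": 2, "stormy": 3}


@dataclass(frozen=True)
class MoodState:
    """Hypothetical per-cycle state carried to the next cycle."""
    mood: str
    pending: Optional[str] = None        # improvement awaiting confirmation
    flags: FrozenSet[str] = frozenset()  # judgments made this cycle


def settle(prev: MoodState, computed: str,
           data_gaps: Sequence[str] = (), backlog_only: bool = False) -> MoodState:
    """Hypothetical helper: turn a computed mood into the reported mood."""
    flags = set()
    if backlog_only:
        flags.add("backlog_discount_applied")
        # The discount can only lower the mood: cap at partly_cloudy.
        if SEVERITY[computed] > SEVERITY["partly_cloudy"]:
            computed = "partly_cloudy"

    # Same or worse: accept at once and drop any pending improvement.
    if SEVERITY[computed] >= SEVERITY[prev.mood]:
        return MoodState(computed, None, frozenset(flags))
    # Better, but a signal is missing: keep the previous mood.
    if data_gaps:
        return MoodState(prev.mood, None, frozenset(flags | {"data_gap_floor"}))
    # Better, and the previous cycle computed the same mood: confirmed.
    if prev.pending == computed:
        return MoodState(computed, None, frozenset(flags))
    # Better for the first time: hold and wait for a confirming cycle.
    return MoodState(prev.mood, computed, frozenset(flags | {"held"}))


tue_1410 = settle(MoodState("sunny"), "overcast")
tue_1530 = settle(tue_1410, "partly_cloudy")
tue_1550 = settle(tue_1530, "partly_cloudy")
# The computed moods for Wednesday are illustrative; the log omits them.
wed_0320 = settle(tue_1550, "sunny", data_gaps=["metrics"])
wed_0940 = settle(wed_0320, "overcast", backlog_only=True)

print([s.mood for s in (tue_1410, tue_1530, tue_1550, wed_0320, wed_0940)])
# ['overcast', 'overcast', 'partly_cloudy', 'partly_cloudy', 'partly_cloudy']
```

The asymmetry matches the log: worsening lands in one cycle, while
improvement needs two agreeing cycles and complete data.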

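Six posts in a week with a live incident. Every skip is logged with its
reason, and every judgment (the hold, the data-gap floor, the backlog
discount) leaves a flag in the stored report. The Wed 09:40 post depends
on that: the mood stayed partly_cloudy, so the post fires off the
`backlog_discount_applied` flip rather than a mood change.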
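
A minimal sketch of how a stored flag could drive a post, with each
report compared with the last posted one. `Report` and `post_trigger`
are hypothetical; the check order follows gates 3, 4 and 6 of the
weather skill, and the trigger strings follow the log, with the resolved
message shortened.

```python
from dataclasses import dataclass, replace
from typing import Optional

SEVERITY = {"sunny": 0, "partly_cloudy": 1, "overcast": 2, "stormy": 3}


@dataclass(frozen=True)
class Report:
    """Hypothetical subset of the stored report."""
    mood: str
    incident: Optional[str] = None          # open incident id, if any
    backlog_discount_applied: bool = False


def post_trigger(last_posted: Report, cur: Report,
                 confirmed: bool = False) -> Optional[str]:
    """Hypothetical helper: return a trigger string, or None to skip."""
    # Gates are checked in order; the first match wins.
    if cur.incident and cur.incident != last_posted.incident:
        return "incident opened"
    # A closed incident is held one confirming cycle.
    if last_posted.incident and not cur.incident and confirmed:
        return f"{last_posted.incident} resolved"
    # Worsening posts immediately; improvement is held one confirming cycle.
    worse = SEVERITY[cur.mood] > SEVERITY[last_posted.mood]
    if cur.mood != last_posted.mood and (worse or confirmed):
        return f"now {cur.mood} (was {last_posted.mood})"
    # The flag flipping on is news even when the mood is unchanged.
    if cur.backlog_discount_applied and not last_posted.backlog_discount_applied:
        return "elevated numbers are backlog, not live"
    return None


tue_post = Report("partly_cloudy", incident="INC-371")
wed_report = replace(tue_post, backlog_discount_applied=True)

print(post_trigger(tue_post, tue_post))    # None
print(post_trigger(tue_post, wed_report))  # elevated numbers are backlog, not live
```

A check on mood alone would have skipped Wed 09:40, since both reports
say partly_cloudy.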
